# Architecture
Source: https://modelcontextprotocol.io/specification/2026-07-28/architecture/index

The Model Context Protocol (MCP) follows a client-host-server architecture in which each
host can run multiple client instances. MCP is a stateless protocol: every request is
self-contained and carries its own protocol version and client capabilities.
This architecture lets users integrate AI capabilities across applications while
maintaining clear security boundaries and isolating concerns. Built on JSON-RPC, MCP
focuses on context exchange between clients and servers.
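
A minimal sketch of what "self-contained" means in practice: the receiver can read the
protocol version and client capabilities from a single message, with no session state.
It assumes `_meta` sits inside `params`, that the version key is named
`io.modelcontextprotocol/protocolVersion`, and that elicitation support is declared under
an `elicitation` key. The `describe_request` helper is hypothetical.

```python
import json

CAPS_KEY = "io.modelcontextprotocol/clientCapabilities"
VERSION_KEY = "io.modelcontextprotocol/protocolVersion"  # assumed key name
SUPPORTED_VERSIONS = {"2026-07-28"}


def describe_request(raw: str) -> dict:
    """Hypothetical helper: inspect one request using only its own contents."""
    message = json.loads(raw)
    meta = message["params"]["_meta"]  # assumed location of _meta
    return {
        "method": message["method"],
        "version_supported": meta[VERSION_KEY] in SUPPORTED_VERSIONS,
        "can_elicit": "elicitation" in meta[CAPS_KEY],  # assumed capability key
    }


request = json.dumps({
    "jsonrpc": "2.0",
    "id": 1,
    "method": "tools/list",
    "params": {
        "_meta": {VERSION_KEY: "2026-07-28", CAPS_KEY: {"elicitation": {}}},
    },
})
summary = describe_request(request)
print(summary)
```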

## Core Components

```mermaid theme={null}
graph LR
    subgraph "Application Host Process"
        H[Host]
        C1[Client 1]
        C2[Client 2]
        C3[Client 3]
        H --> C1
        H --> C2
        H --> C3
    end

    subgraph "Local machine"
        S1[Server 1<br>Files & Git]
        S2[Server 2<br>Database]
        R1[("Local<br>Resource A")]
        R2[("Local<br>Resource B")]

        C1 --> S1
        C2 --> S2
        S1 <--> R1
        S2 <--> R2
    end

    subgraph "Internet"
        S3[Server 3<br>External APIs]
        R3[("Remote<br>Resource C")]

        C3 --> S3
        S3 <--> R3
    end
```

### Host

The host process acts as the container and coordinator:

* Creates and manages multiple client instances
* Controls client connection permissions and lifecycle
* Enforces security policies and consent requirements
* Handles user authorization decisions
* Coordinates AI/LLM integration
* Manages context aggregation across clients
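
One possible shape for these responsibilities is sketched here: the host gates each
connection on user consent, owns the client lifecycle, and merges context from all
clients. The `Host` and `Client` classes, their methods, and the server names are
hypothetical and are not an SDK API.

```python
from dataclasses import dataclass, field
from typing import Callable


@dataclass
class Client:
    """Hypothetical client bound to a single server."""
    server_name: str
    fetch_context: Callable[[], list[str]]  # stands in for real protocol calls


@dataclass
class Host:
    """Hypothetical host that owns all clients."""
    ask_consent: Callable[[str], bool]
    clients: dict[str, Client] = field(default_factory=dict)

    def connect(self, server_name: str, fetch: Callable[[], list[str]]) -> None:
        # The host, not the client, decides whether a connection is allowed.
        if not self.ask_consent(server_name):
            raise PermissionError(f"user declined {server_name}")
        self.clients[server_name] = Client(server_name, fetch)

    def disconnect(self, server_name: str) -> None:
        self.clients.pop(server_name, None)

    def aggregate_context(self) -> list[str]:
        # Label each item with its origin so the host can track provenance.
        return [
            f"[{name}] {item}"
            for name, client in self.clients.items()
            for item in client.fetch_context()
        ]


host = Host(ask_consent=lambda name: name != "external-apis")
host.connect("files", lambda: ["README.md"])
host.connect("database", lambda: ["users table"])
try:
    host.connect("external-apis", lambda: ["weather"])
except PermissionError as error:
    print(error)  # user declined external-apis

print(host.aggregate_context())  # ['[files] README.md', '[database] users table']
```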

### Clients

Each client is created by the host and acts as its link to a server:

* Communicates with exactly one server
* Attaches protocol version and capabilities to every request
* Routes protocol messages bidirectionally
* Manages subscriptions and notifications
* Maintains security boundaries between servers

A host application creates and manages multiple clients, each of which has a 1:1
relationship with a particular server.
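
A rough sketch of a client under these rules: it is bound to one server's transport,
stamps every outgoing request with version and capability metadata, and separates
incoming responses from notifications. The `Client` class is hypothetical. The
`io.modelcontextprotocol/protocolVersion` key, the placement of `_meta` inside `params`,
and treating every incoming message with an `id` as a response are assumptions.

```python
import itertools
from typing import Callable, Optional

CAPS_KEY = "io.modelcontextprotocol/clientCapabilities"
VERSION_KEY = "io.modelcontextprotocol/protocolVersion"  # assumed key name


class Client:
    """Hypothetical client; `send` writes to exactly one server."""

    def __init__(self, send: Callable[[dict], None], version: str, caps: dict):
        self._send = send
        self._meta = {VERSION_KEY: version, CAPS_KEY: caps}
        self._ids = itertools.count(1)
        self.responses: dict[int, dict] = {}
        self.notifications: list[dict] = []

    def request(self, method: str, params: Optional[dict] = None) -> int:
        params = params or {}
        # Keep any caller-supplied _meta entries and add the per-request metadata.
        meta = {**params.get("_meta", {}), **self._meta}
        request_id = next(self._ids)
        self._send({
            "jsonrpc": "2.0",
            "id": request_id,
            "method": method,
            "params": {**params, "_meta": meta},  # assumed location of _meta
        })
        return request_id

    def receive(self, message: dict) -> None:
        # JSON-RPC notifications have no id; others are assumed to be responses.
        if "id" in message:
            self.responses[message["id"]] = message
        else:
            self.notifications.append(message)


outbox: list[dict] = []  # stands in for the transport
client = Client(outbox.append, "2026-07-28", {"elicitation": {}})
first = client.request("server/discover")
second = client.request("tools/list")
client.receive({"jsonrpc": "2.0", "id": first, "result": {}})
client.receive({"jsonrpc": "2.0", "method": "notifications/subscriptions/acknowledged"})
```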

### Servers

Servers provide specialized context and capabilities:

* Expose resources, tools, and prompts via MCP primitives
* Operate independently with focused responsibilities
* Request client input (e.g. elicitation[^deprecated-input]) via `InputRequiredResult` within a reply
* Must respect security constraints
* Can be local processes or remote services

[^deprecated-input]: Sampling and roots requests are also delivered via `InputRequiredResult`, but both are deprecated as of protocol version `2026-07-28` and should not be used in new implementations. See [Deprecated Features](/specification/2026-07-28/deprecated).
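
The server side of requesting client input can be sketched as a handler that replies with
`InputRequiredResult` when it lacks an answer, and finishes once the request arrives with
one. The `ToolResult` type, the `delete_file` tool, and the `confirm_delete` and `confirm`
keys are hypothetical stand-ins.

```python
from dataclasses import dataclass
from typing import Optional, Union


@dataclass
class InputRequiredResult:
    inputRequests: dict  # map of requests the client must fulfill
    resultType: str = "input_required"


@dataclass
class ToolResult:  # hypothetical final result type
    text: str


def delete_file(
    path: str, client_caps: dict, input_responses: Optional[dict] = None
) -> Union[InputRequiredResult, ToolResult]:
    """Hypothetical tool that needs confirmation before acting."""
    if input_responses is None:
        # Only ask for input the client said it can provide.
        if "elicitation" not in client_caps:
            return ToolResult("Refused: confirmation is not available")
        return InputRequiredResult({
            "confirm_delete": {
                "method": "elicitation/create",
                "params": {
                    "mode": "form",
                    "message": f"Delete {path}?",
                    "requestedSchema": {
                        "type": "object",
                        "properties": {"confirm": {"type": "boolean"}},
                        "required": ["confirm"],
                    },
                },
            }
        })
    answer = input_responses.get("confirm_delete", {})
    if answer.get("action") != "accept" or not answer.get("content", {}).get("confirm"):
        return ToolResult("Cancelled")
    return ToolResult(f"Deleted {path}")  # simulated; nothing is removed


caps = {"elicitation": {}}
first_reply = delete_file("notes.txt", caps)
final_reply = delete_file(
    "notes.txt",
    caps,
    {"confirm_delete": {"action": "accept", "content": {"confirm": True}}},
)
print(final_reply.text)  # Deleted notes.txt
```

Because the handler depends only on its arguments, it keeps nothing in memory between the
two calls.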

## Design Principles

Four design principles inform MCP's architecture and implementation:

1. **Servers should be extremely easy to build**
   * Host applications handle complex orchestration responsibilities
   * Servers focus on specific, well-defined capabilities
   * Simple interfaces minimize implementation overhead
   * Clear separation enables maintainable code

2. **Servers should be highly composable**
   * Each server provides focused functionality in isolation
   * Multiple servers can be combined seamlessly
   * A shared protocol enables interoperability
   * Modular design supports extensibility

3. **Servers should not be able to read the whole conversation, nor "see into" other
   servers**
   * Servers receive only necessary contextual information
   * Full conversation history stays with the host
   * Each server is isolated from the other servers
   * Cross-server interactions are controlled by the host
   * The host process enforces security boundaries

4. **Features can be added to servers and clients progressively**
   * The core protocol provides the minimal required functionality
   * Additional capabilities can be negotiated as needed
   * Servers and clients evolve independently
   * The protocol is designed for future extensibility
   * Backwards compatibility is maintained
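
Principles 2 and 3 can be illustrated together with a small sketch: the host keeps the
conversation history, each server sees only the arguments of its own call, and data moves
between servers only when the host passes it along. The `Host` class and both servers are
hypothetical, and plain functions stand in for clients and their connections.

```python
import copy
from typing import Callable


class Host:
    """Hypothetical host that owns the history and brokers every call."""

    def __init__(self, servers: dict[str, Callable[[dict], str]]):
        self._servers = servers
        self.history: list[str] = []

    def call(self, server: str, arguments: dict) -> str:
        # Pass a copy of the arguments only; the history is never sent.
        result = self._servers[server](copy.deepcopy(arguments))
        self.history.append(f"{server}: {result}")
        return result


seen: dict[str, list[dict]] = {"files": [], "database": []}  # what each server received


def files_server(arguments: dict) -> str:  # hypothetical server
    seen["files"].append(arguments)
    return "alice,bob"


def database_server(arguments: dict) -> str:  # hypothetical server
    seen["database"].append(arguments)
    return f"inserted {len(arguments['rows'])} rows"


host = Host({"files": files_server, "database": database_server})
host.history.append("user: import users.csv into the database")

# The host composes the two servers; they never talk to each other directly.
content = host.call("files", {"path": "users.csv"})
status = host.call("database", {"rows": content.split(",")})
print(status)  # inserted 2 rows
```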

## Capability Negotiation

MCP uses capability-based negotiation: clients and servers each declare the features they
support. Clients include their capabilities on every request, under the
`io.modelcontextprotocol/clientCapabilities` key of `_meta`. Servers advertise their
capabilities in response to
[`server/discover`](/specification/2026-07-28/server/discover), which clients may call before
any other request to learn those capabilities up front.

* Servers declare capabilities such as tool support, resource subscriptions, and prompt
  templates
* Clients declare capabilities such as elicitation handling
* Both parties must respect declared capabilities throughout the interaction
* Additional capabilities can be negotiated through extensions to the protocol
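
A minimal sketch of how a client might use a `server/discover` result: pick a protocol
version both sides support, then record which features the server declared. The field
names (`supportedVersions`, `capabilities`, `tools`, `resources.subscribe`, `prompts`), the
older version string, and the "newest common version" policy are assumptions made for
illustration.

```python
def choose_version(discovery: dict, client_versions: set[str]) -> str:
    """Hypothetical policy: use the newest version both sides support."""
    common = set(discovery["supportedVersions"]) & client_versions  # assumed field
    if not common:
        raise RuntimeError("no mutually supported protocol version")
    return max(common)  # YYYY-MM-DD strings sort chronologically


def declared_features(discovery: dict) -> dict[str, bool]:
    """Hypothetical helper: anything the server did not declare is unavailable."""
    caps = discovery.get("capabilities", {})  # assumed field and key names
    return {
        "tools": "tools" in caps,
        "prompts": "prompts" in caps,
        "subscriptions": bool(caps.get("resources", {}).get("subscribe")),
    }


discovery = {  # illustrative server/discover result
    "supportedVersions": ["2025-11-25", "2026-07-28"],
    "capabilities": {"tools": {}, "resources": {"subscribe": True}},
}
version = choose_version(discovery, {"2026-07-28"})
features = declared_features(discovery)
print(version)   # 2026-07-28
print(features)  # {'tools': True, 'prompts': False, 'subscriptions': True}
```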

```mermaid theme={null}
sequenceDiagram
    participant Host
    participant Client
    participant Server

    opt Discovery
        Client->>Server: server/discover
        Server-->>Client: supported versions + capabilities
    end

    loop Client Requests
        Host->>Client: User- or model-initiated action
        Client->>Server: Request (with _meta: version, clientCapabilities)
        alt Server requires client input
            Server-->>Client: InputRequiredResult (e.g. elicitation/create)
            Client->>Host: Ask user for input
            Host-->>Client: User response
            Client->>Server: Original request (with input)
        end
        Server-->>Client: Response
        Client-->>Host: Update UI or respond to model
    end

    opt Subscriptions
        Client->>Server: subscriptions/listen (toolsListChanged, resourceSubscriptions, …)
        Server--)Client: notifications/subscriptions/acknowledged
        loop Stream
            Server--)Client: notifications/* (tagged with subscriptionId)
        end
    end
```
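
The "Client Requests" loop in the diagram can be sketched from the client's side: send the
request, and if the server needs input, ask the host and resend the original request with
the answer attached. The `max_rounds` limit and all function names are hypothetical;
JSON-RPC envelopes, `_meta`, and `requestState` are omitted for brevity.

```python
from typing import Callable


def run_request(
    send: Callable[[dict], dict],
    ask_user: Callable[[str], dict],
    request: dict,
    max_rounds: int = 5,  # hypothetical guard against endless prompting
) -> dict:
    for _ in range(max_rounds):
        result = send(request)
        if result.get("resultType") != "input_required":
            return result
        answers = {}
        for key, item in result.get("inputRequests", {}).items():
            content = ask_user(item["params"]["message"])  # the host prompts the user
            answers[key] = {"action": "accept", "content": content}
        params = {**request["params"], "inputResponses": answers}
        request = {**request, "params": params}  # original request plus input
    raise RuntimeError("server kept requesting input")


sent: list[dict] = []


def fake_server(request: dict) -> dict:
    """Hypothetical server that needs a branch name before it can answer."""
    sent.append(request)
    if "inputResponses" not in request["params"]:
        return {
            "resultType": "input_required",
            "inputRequests": {
                "pick_branch": {
                    "method": "elicitation/create",
                    "params": {
                        "message": "Which branch?",
                        "requestedSchema": {
                            "type": "object",
                            "properties": {"branch": {"type": "string"}},
                            "required": ["branch"],
                        },
                    },
                }
            },
        }
    branch = request["params"]["inputResponses"]["pick_branch"]["content"]["branch"]
    return {
        "resultType": "complete",
        "content": [{"type": "text", "text": f"checked out {branch}"}],
    }


response = run_request(
    fake_server,
    lambda prompt: {"branch": "main"},
    {"method": "tools/call", "params": {"name": "checkout"}},
)
print(response["content"][0]["text"])  # checked out main
```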

Each capability unlocks specific protocol features on a per-request basis. For example:

* Implemented [server features](/specification/2026-07-28/server) must be advertised in the
  server's capabilities
* Receiving resource update notifications requires opening a
  [`subscriptions/listen`](/specification/2026-07-28/basic/patterns/subscriptions) stream
  with the desired resource URIs
* [Tool](/specification/2026-07-28/server/tools) invocation requires the server to declare tool capabilities
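
These rules can be sketched as two checks: a client-side gate that compares a method with
the server's declared capabilities, and a server-side registry that emits resource updates
only on streams that listed the URI. The `is_allowed` gate and the `Subscriptions` class
are hypothetical helpers.

```python
# Mapping from method to the capability the server must declare.
REQUIRED_CAPABILITY = {
    "tools/call": "tools",
    "resources/read": "resources",
    "prompts/get": "prompts",
}


def is_allowed(method: str, server_caps: dict) -> bool:
    """Hypothetical gate: methods absent from the table are not checked."""
    required = REQUIRED_CAPABILITY.get(method)
    return required is None or required in server_caps


class Subscriptions:
    """Hypothetical registry of open subscriptions/listen streams."""

    def __init__(self) -> None:
        self._streams: dict[str, set[str]] = {}

    def listen(self, subscription_id: str, uris: list[str]) -> None:
        # subscription_id is the JSON-RPC ID of the subscriptions/listen request.
        self._streams[subscription_id] = set(uris)

    def resource_updated(self, uri: str) -> list[dict]:
        # One notification per stream that asked for this URI.
        return [
            {
                "method": "notifications/resources/updated",
                "params": {
                    "_meta": {"io.modelcontextprotocol/subscriptionId": sid},
                    "uri": uri,
                },
            }
            for sid, uris in self._streams.items()
            if uri in uris
        ]


server_caps = {"tools": {}, "resources": {}}
print(is_allowed("tools/call", server_caps))   # True
print(is_allowed("prompts/get", server_caps))  # False

subs = Subscriptions()
subs.listen("sub-1", ["file:///a.txt"])
print(len(subs.resource_updated("file:///a.txt")))  # 1
print(len(subs.resource_updated("file:///b.txt")))  # 0
```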

Capability negotiation lets clients and servers each know which features the other
supports while keeping the protocol extensible.